# Connectors

## Local MCP Server

This plugin uses a **local MCP server** instead of a remote connector.
The PDF server runs on your machine, launched via `npx`, and communicates over stdio.

| Category | Server | How it runs |
|----------|--------|-------------|
| PDF viewer & annotator | `@modelcontextprotocol/server-pdf` | Local stdio via `npx` (auto-installed) |
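
The MCP host starts the server for you, but a minimal sketch shows what "local stdio via `npx`" means: the server is a child process, and JSON-RPC messages travel over its stdin and stdout, one per line. The names `frame` and `startServer` are hypothetical.

```javascript
const { spawn } = require("node:child_process");

// Hypothetical helper: serialize one JSON-RPC message as a single line.
// JSON.stringify escapes newlines inside strings, so the only raw "\n" is the delimiter.
function frame(message) {
  return JSON.stringify(message) + "\n";
}

// Hypothetical helper: start the server with stdin and stdout piped for messages,
// and stderr passed through so any logs stay visible.
function startServer({ command, args }) {
  return spawn(command, args, { stdio: ["pipe", "pipe", "inherit"] });
}
```

A client would call `startServer(...)`, write `frame(...)` output to the child's `stdin`, and read replies line by line from its `stdout`. On Windows, spawning `npx` typically also requires the `shell: true` option.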

### Requirements

- Node.js >= 18
- Internet access to download the server package via `npx` and to open remote PDFs (arXiv, bioRxiv, etc.)
- No API keys or authentication needed
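
The Node.js requirement above can be checked with a short script. This is a minimal sketch that compares only the major version; `meetsMinimum` is a hypothetical helper, not part of the plugin.

```javascript
// Minimum major version from the requirements list.
const MIN_MAJOR = 18;

// Hypothetical helper: accepts "18.19.0" or "v18.19.0" and compares the major version.
function meetsMinimum(version, min = MIN_MAJOR) {
  const major = Number.parseInt(version.replace(/^v/, ""), 10);
  return major >= min;
}

// process.versions.node holds the version of the running Node.js binary.
const current = process.versions.node;
console.log(
  meetsMinimum(current)
    ? `Node.js ${current} meets the requirement`
    : `Node.js ${current} is too old; install ${MIN_MAJOR} or later`
);
```

Running `node --version` in a terminal gives the same information for a manual check.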
