# PDF Viewer Plugin

View, annotate, and sign PDFs in a live interactive viewer. Mark up
contracts, fill forms with visual feedback, stamp approvals, and place
signatures — then download the annotated copy.

## What It Does

- **Open PDFs** from local files or direct HTTPS links (arXiv, bioRxiv, etc.)
- **Annotate collaboratively** — Claude proposes highlights, notes, and
  stamps section by section; you review each batch in the viewer
- **Fill forms** — guided field-by-field completion with live preview
- **Sign documents** — place signature/initials images on the page
- **Stamp approvals** — APPROVED, DRAFT, CONFIDENTIAL, or any custom label
- **Download** — export the annotated PDF from the viewer toolbar

## Commands

| Command | What it does |
|---------|-------------|
| `/pdf-viewer:open` | Open a PDF in the interactive viewer |
| `/pdf-viewer:annotate` | Walk through the document, propose and apply markup, and review it together |
| `/pdf-viewer:fill-form` | Fill PDF form fields interactively |
| `/pdf-viewer:sign` | Place a signature or initials image on the page |

## When to Use This vs. Just Reading a PDF

This plugin is for **interactive, visual workflows** — when you want to
see the document, mark it up, and download an annotated copy.

If you just want Claude to **summarize or extract text** from a PDF,
skip this plugin. Claude can read PDF files natively, which is faster
when you only need the content.

## How It Works

This plugin uses a **local MCP server** (`@modelcontextprotocol/server-pdf`)
that runs on your machine via `npx`. It needs no API keys or remote
services, and it starts automatically when the plugin loads.
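
As a rough picture of what "runs via `npx`" means, the sketch below builds
the kind of launch entry an MCP client uses to start a local server. It
assumes the common `mcpServers` config shape; the entry name `pdf` is
hypothetical, and the plugin's real config may pass additional arguments.

```typescript
// How an MCP client launches a local server: a command plus its arguments.
interface McpServerEntry {
  command: string;
  args: string[];
}

// Assumption: the common `mcpServers` layout. The key "pdf" is hypothetical,
// and the plugin's actual entry may include more arguments.
const mcpConfig: { mcpServers: Record<string, McpServerEntry> } = {
  mcpServers: {
    pdf: {
      command: "npx",
      // `-y` skips npx's install confirmation prompt.
      args: ["-y", "@modelcontextprotocol/server-pdf"],
    },
  },
};

console.log(JSON.stringify(mcpConfig, null, 2));
```

You don't need to write this yourself. It only shows that startup amounts
to spawning a local process, with no credentials involved.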

## Requirements

- Node.js >= 18
- Internet access for remote PDFs (arXiv, etc.) and for the first `npx`
  download of the server package
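
To check the Node.js requirement from a script, one minimal approach is to
compare the major version number. The helper `meetsNodeRequirement` is
hypothetical and not part of the plugin; it accepts the string printed by
`node --version`, with or without the leading `v`.

```typescript
// Hypothetical helper: true when the major version is at least `minMajor`.
function meetsNodeRequirement(version: string, minMajor = 18): boolean {
  // Drop a leading "v"; parseInt then stops at the first dot.
  const major = parseInt(version.replace(/^v/, ""), 10);
  // Unparseable input yields NaN, which fails the comparison.
  return major >= minMajor;
}

console.log(meetsNodeRequirement("v18.19.0")); // true
console.log(meetsNodeRequirement("16.20.2")); // false
```

Inside a Node.js script, pass `process.version` to check the running runtime.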

## Supported PDF Sources

- Local files (file paths in your working directory)
- [arXiv](https://arxiv.org) — `/abs/` URLs auto-convert to PDF
- Any direct HTTPS PDF URL (bioRxiv, Zenodo, OSF, etc. — use the PDF
  link, not the landing page)
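
The URL rules above can be sketched as follows. This is an illustration,
not the server's actual code: `toPdfUrl` is a hypothetical helper that
swaps the `/abs/` prefix for `/pdf/` on arXiv links.

```typescript
// Hypothetical helper: map a remote source URL to the URL to fetch.
function toPdfUrl(input: string): string {
  const url = new URL(input);
  if (url.protocol !== "https:") {
    throw new Error(`Expected an HTTPS URL, got: ${input}`);
  }
  // arXiv serves the PDF for /abs/<id> at /pdf/<id>.
  if (url.hostname === "arxiv.org" || url.hostname === "www.arxiv.org") {
    url.pathname = url.pathname.replace(/^\/abs\//, "/pdf/");
  }
  // Other hosts pass through unchanged, so the link must point at the PDF.
  return url.toString();
}

console.log(toPdfUrl("https://arxiv.org/abs/1706.03762"));
// https://arxiv.org/pdf/1706.03762
console.log(toPdfUrl("https://example.org/paper.pdf"));
// https://example.org/paper.pdf
```

Because only arXiv links are rewritten in this sketch, a landing-page URL
from another site would fetch HTML rather than a PDF.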

## Signature Disclaimer

`/pdf-viewer:sign` places a **visual** signature image on the page. It is not
a certified or cryptographic digital signature. For legally binding
e-signatures, use a dedicated signing service.
